# claude-tag-troubleshoot

A Claude Code plugin that helps you **set up** and **debug** @Claude, the
agent that responds when you tag `@Claude` in a connected chat surface. The
agent is backed by remote Claude Code sessions.

It does two things:

1. Explains the configuration model (agents, agent scopes, identity profiles,
   connections, GitHub repos, custom instructions) and how settings inherit
   from organization → workspace → channel.
2. Diagnoses, from **inside a running session**, why a plugin or skill you
   configured in admin settings isn't loading, and tells you how to fix it.
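
To make the organization → workspace → channel chain concrete, here is a
minimal sketch of per-field inheritance: custom instructions are concatenated,
and every identity profile bound to any scope in the chain applies. The
`resolve_settings` helper and all keys and values are hypothetical; the
inheritance table in `config-guide` is the reference for how each setting
actually behaves.

```python
def resolve_settings(organization: dict, workspace: dict, channel: dict) -> dict:
    """Hypothetical helper: layer scopes from broadest to narrowest."""
    resolved = {"identity_profiles": [], "custom_instructions": []}
    for scope in (organization, workspace, channel):
        # Identity profiles: additive union across the chain.
        for profile in scope.get("identity_profiles", []):
            if profile not in resolved["identity_profiles"]:
                resolved["identity_profiles"].append(profile)
        # Custom instructions: appended after the parents', never replacing them.
        if scope.get("custom_instructions"):
            resolved["custom_instructions"].append(scope["custom_instructions"])
    return resolved


# Hypothetical keys and values, for illustration only.
organization = {"identity_profiles": ["org-default"], "custom_instructions": "Be concise."}
workspace = {"identity_profiles": ["engineering"]}
channel = {"custom_instructions": "Reply with code samples."}

effective = resolve_settings(organization, workspace, channel)
print(effective["identity_profiles"])    # ['org-default', 'engineering']
print(effective["custom_instructions"])  # ['Be concise.', 'Reply with code samples.']
```

For these two settings, a channel only adds to what the workspace and the
organization provide; it does not replace their values.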

## What's included

### Skills

| Skill | Purpose |
|---|---|
| `config-guide` | Reference for agents, agent scopes, identity profiles, presets, connections, rules, GitHub repos, and custom instructions, plus the inheritance table and best practices. |
| `debug-plugins` | Step-by-step in-container diagnostic: inspects mount directories, the launch command, and startup logs to determine which configured plugins/skills loaded, which failed, and why. |
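
The three checks listed for `debug-plugins` (mount directories, launch command,
startup logs) can be sketched as below. This is an illustration, not the
skill's implementation: the `diagnose` helper, the `launcher` command, the
plugin names, and the sample log line are all hypothetical.

```python
import shlex
import tempfile
from pathlib import Path


def diagnose(configured, mount_dir: Path, launch_command: str, startup_log: str) -> dict:
    """Hypothetical helper: report the first failed check for each plugin."""
    args = shlex.split(launch_command)
    passed = [args[i + 1] for i, arg in enumerate(args[:-1]) if arg == "--plugin-dir"]
    report = {}
    for name in configured:
        # Each plugin is a zip: /mnt/account-plugins/<name>.zip.
        plugin_zip = mount_dir / f"{name}.zip"
        # This helper's filter: lines with "error" and the plugin name as a word.
        errors = [
            line for line in startup_log.splitlines()
            if name in line.split() and "error" in line.lower()
        ]
        if not plugin_zip.is_file():
            report[name] = "not mounted"
        elif str(plugin_zip) not in passed:
            # Each configured plugin should appear as --plugin-dir <zip path>.
            report[name] = "mounted but missing from the launch command"
        elif errors:
            report[name] = f"startup error: {errors[0]}"
        else:
            report[name] = "no problem found"
    return report


# Build a fake session: "delta" is never mounted and "beta" is never launched.
# The temporary directory stands in for /mnt/account-plugins.
with tempfile.TemporaryDirectory() as tmp:
    mount = Path(tmp)
    for plugin in ("alpha", "beta", "gamma"):
        (mount / f"{plugin}.zip").touch()
    command = shlex.join([
        "launcher",
        "--plugin-dir", str(mount / "alpha.zip"),
        "--plugin-dir", str(mount / "gamma.zip"),
    ])
    log = "ERROR gamma manifest could not be parsed"  # hypothetical log line
    report = diagnose(["alpha", "beta", "gamma", "delta"], mount, command, log)

for plugin, status in report.items():
    print(f"{plugin}: {status}")
```

The sketch runs the checks in that order and reports the first failure for
each plugin.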

### Commands

| Command | Purpose |
|---|---|
| `/claude-tag-troubleshoot:debug-plugins` (short form: `/debug-plugins`) | Runs the `debug-plugins` skill against the current session and reports findings with specific fixes. |

## License

Apache 2.0
